# Connectors

## How tool references work

Plugin files use `~~category` as a placeholder for whatever tool the user connects in that category. For example, `~~project tracker` might mean Linear, Asana, Jira, or any other tracker with an MCP server.
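
The substitution can be pictured as a lookup from category name to connected tool. This is a minimal sketch of the idea, not how the plugin runtime actually resolves placeholders. The function `resolve_placeholders`, the `connected` mapping, and the sample sentence are hypothetical.

```python
import re


def resolve_placeholders(text: str, connected: dict[str, str]) -> str:
    """Hypothetical helper: replace each `~~category` with its connected tool."""
    if not connected:
        return text
    # Categories can contain spaces, so match known names rather than single
    # words, trying longer names first in case one name is a prefix of another.
    names = sorted(connected, key=len, reverse=True)
    pattern = re.compile("~~(" + "|".join(map(re.escape, names)) + r")\b")
    return pattern.sub(lambda match: connected[match.group(1)], text)


# Assumption: this user connected Linear and Slack.
connected = {"project tracker": "Linear", "chat": "Slack"}
step = "Pull open issues from ~~project tracker and post a summary to ~~chat."
print(resolve_placeholders(step, connected))
# Pull open issues from Linear and post a summary to Slack.
```

In this sketch, a placeholder with no connected tool stays in the text unchanged, which makes a missing connector easy to spot.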

Plugins are **tool-agnostic**: they describe workflows in terms of categories (project tracker, design, product analytics, etc.) rather than specific products. The `.mcp.json` file pre-configures specific MCP servers, but any MCP server in the same category works in their place.
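
One way to see why servers are interchangeable is to compare which categories two configurations cover. This is a rough sketch that assumes `.mcp.json` lists servers under a top-level `mcpServers` key. The server keys, the `SERVER_CATEGORY` map, and `covered_categories` are hypothetical, and the per-server connection settings are left empty.

```python
import json

# Hypothetical map from server key to the category that server fills.
SERVER_CATEGORY = {
    "linear": "project tracker",
    "shortcut": "project tracker",
    "figma": "design",
}


def covered_categories(mcp_json: str) -> set[str]:
    """Hypothetical helper: categories filled by the servers in a config."""
    # Assumption: servers live under a top-level "mcpServers" object.
    servers = json.loads(mcp_json).get("mcpServers", {})
    # Servers with no known category are ignored.
    return {SERVER_CATEGORY[name] for name in servers if name in SERVER_CATEGORY}


# Connection settings are omitted; only the server keys matter here.
default = '{"mcpServers": {"linear": {}, "figma": {}}}'
swapped = '{"mcpServers": {"shortcut": {}, "figma": {}}}'
print(covered_categories(default) == covered_categories(swapped))  # True
```

Swapping Linear for Shortcut leaves the covered categories unchanged, so a workflow written against `~~project tracker` needs no edits.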

## Connectors for this plugin

| Category | Placeholder | Included servers | Other options |
|----------|-------------|-----------------|---------------|
| Calendar | `~~calendar` | Google Calendar | Microsoft 365 |
| Chat | `~~chat` | Slack | Microsoft Teams |
| Competitive intelligence | `~~competitive intelligence` | Similarweb | Crayon, Klue |
| Design | `~~design` | Figma | Sketch, Adobe XD |
| Email | `~~email` | Gmail | Microsoft 365 |
| Knowledge base | `~~knowledge base` | Notion | Confluence, Guru, Coda |
| Meeting transcription | `~~meeting transcription` | Fireflies | Gong, Dovetail, Otter.ai |
| Product analytics | `~~product analytics` | Amplitude, Pendo | Mixpanel, Heap, FullStory |
| Project tracker | `~~project tracker` | Linear, Asana, monday.com, ClickUp, Atlassian (Jira/Confluence) | Shortcut, Basecamp |
| User feedback | `~~user feedback` | Intercom | Productboard, Canny, UserVoice |
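
The Placeholder column can also serve as an allow-list for checking that a plugin file references only these categories. A minimal sketch follows. The category names come from the table, while `unknown_placeholders` and the `~~crm` example are hypothetical.

```python
import re

# Category names from the Placeholder column, without the `~~` prefix.
CATEGORIES = (
    "calendar",
    "chat",
    "competitive intelligence",
    "design",
    "email",
    "knowledge base",
    "meeting transcription",
    "product analytics",
    "project tracker",
    "user feedback",
)

_KNOWN = "|".join(map(re.escape, CATEGORIES))
# Match `~~word` only when the text after `~~` is not a listed category.
_UNKNOWN = re.compile(rf"~~(?!(?:{_KNOWN})\b)(\w+)")


def unknown_placeholders(text: str) -> list[str]:
    """Hypothetical helper: first word of each placeholder not in the table."""
    return _UNKNOWN.findall(text)


# Assumption: `~~crm` stands in for a category this plugin does not define.
print(unknown_placeholders("Check ~~calendar, then log the deal in ~~crm."))
# ['crm']
```

Markdown strikethrough (`~~text~~`) uses the same prefix, so this simple check would flag it as well.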
