# Product Management Plugin

A product management plugin designed primarily for [Cowork](https://claude.com/product/cowork), Anthropic's agentic desktop application; it also works in Claude Code. It covers the full PM workflow: writing feature specs, managing roadmaps, communicating with stakeholders, synthesizing user research, analyzing competitors, and tracking product metrics.

## Installation

```
# Register the marketplace that hosts the plugin
claude plugin marketplace add anthropics/knowledge-work-plugins
# Install the plugin from that marketplace
claude plugin install product-management@knowledge-work-plugins
```

## What It Does

This plugin gives you an AI-powered product management partner that can help with:

- **Feature Specs & PRDs**: Generate structured product requirements documents (PRDs) from a problem statement or feature idea. Includes user stories, requirements prioritization, success metrics, and scope management.
- **Roadmap Planning**: Create, update, and reprioritize your product roadmap. Supports Now/Next/Later, quarterly themes, and OKR-aligned formats with dependency mapping.
- **Stakeholder Updates**: Generate status updates tailored to your audience (executives, engineering, customers). Pulls context from connected tools so you don't have to assemble each weekly update by hand.
- **User Research Synthesis**: Turn interview notes, survey data, and support tickets into structured insights. Identifies themes, builds personas, and surfaces opportunity areas with supporting evidence.
- **Competitive Analysis**: Research competitors and generate briefs with feature comparisons, positioning analysis, and strategic implications.
- **Metrics Review**: Analyze product metrics, identify trends, compare results against targets, and surface actionable insights.
- **Product Brainstorming**: Explore problem spaces, generate ideas, and stress-test product thinking with a partner that challenges your assumptions. Supports divergent ideation, assumption testing, and strategy exploration using frameworks such as How Might We, Jobs-to-be-Done, First Principles, and Opportunity Solution Trees.
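
To make "dependency mapping" on a Now/Next/Later roadmap concrete, here is a minimal sketch of one check it could involve: flagging items scheduled earlier than something they depend on. The item names, data layout, and `find_conflicts` helper are hypothetical and are not the plugin's own logic.

```python
# Hypothetical illustration: names and data are made up, not taken from the plugin.
HORIZONS = {"Now": 0, "Next": 1, "Later": 2}  # lower number = earlier horizon


def find_conflicts(roadmap, depends_on):
    """Return (item, dependency) pairs where the dependency lands later than the item."""
    return [
        (item, dep)
        for item, deps in depends_on.items()
        for dep in deps
        if HORIZONS[roadmap[dep]] > HORIZONS[roadmap[item]]
    ]


roadmap = {"SSO": "Now", "Audit logs": "Next", "Role model": "Later"}
depends_on = {"SSO": ["Role model"], "Audit logs": ["SSO"]}

print(find_conflicts(roadmap, depends_on))  # [('SSO', 'Role model')]
```

The sketch treats a dependency in the same horizon as acceptable, since ordering within a horizon is not recorded in this format.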

## Commands

| Command | What It Does |
|---|---|
| `/write-spec` | Write a feature spec or PRD from a problem statement |
| `/roadmap-update` | Update, create, or reprioritize your roadmap |
| `/stakeholder-update` | Generate a stakeholder update (weekly, monthly, launch) |
| `/synthesize-research` | Synthesize user research from interviews, surveys, and tickets |
| `/competitive-brief` | Create a competitive analysis brief |
| `/metrics-review` | Review and analyze product metrics |
| `/brainstorm` | Brainstorm a product idea, problem space, or strategic question with a thinking partner |

## Skills

| Skill | What It Covers |
|---|---|
| `feature-spec` | PRD structure, user stories, requirements categorization, acceptance criteria |
| `roadmap-management` | Prioritization frameworks (RICE, MoSCoW), roadmap formats, dependency mapping |
| `stakeholder-comms` | Update templates by audience, risk communication, decision documentation |
| `user-research-synthesis` | Thematic analysis, affinity mapping, persona development, opportunity sizing |
| `competitive-analysis` | Feature comparison matrices, positioning analysis, win/loss analysis |
| `metrics-tracking` | Product metrics hierarchy, goal setting (OKRs), dashboard design, review cadences |
| `product-brainstorming` | Brainstorming modes (problem exploration, solution ideation, assumption testing, strategy), PM frameworks, session structure, thinking partner behaviors |
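
The RICE framework listed under `roadmap-management` is commonly computed as Reach × Impact × Confidence / Effort. The minimal sketch below ranks a backlog that way. The feature names, numbers, units, and `rice_score` helper are assumptions for illustration, not the skill's implementation.

```python
# Hypothetical illustration: features and numbers are made up.
def rice_score(reach, impact, confidence, effort):
    """Common RICE formula: (reach * impact * confidence) / effort."""
    return reach * impact * confidence / effort


# Assumed units: reach in users per quarter, impact as a relative multiplier,
# confidence as a fraction from 0 to 1, effort in person-months.
backlog = {
    "SSO": (500, 3, 0.8, 4),
    "AI search": (2000, 1, 0.5, 5),
    "Onboarding revamp": (1200, 2, 0.5, 3),
}

# Highest score first.
ranked = sorted(backlog, key=lambda name: rice_score(*backlog[name]), reverse=True)
for name in ranked:
    print(f"{name}: {rice_score(*backlog[name]):.0f}")
# Onboarding revamp: 400
# SSO: 300
# AI search: 200
```

Scores are only comparable when every item uses the same units and time window.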

## Example Workflows

### Writing a PRD

```
You: /write-spec
Claude: What feature or problem are you speccing out?
You: We need to add SSO support for enterprise customers
Claude: [Asks about target users, constraints, success metrics]
Claude: [Generates full PRD with problem statement, user stories, requirements, success metrics, open questions]
```

### Preparing a Stakeholder Update

```
You: /stakeholder-update
Claude: What type of update? (weekly, monthly, launch, ad-hoc)
You: Weekly update for the exec team
Claude: [Pulls context from project management tool, chat, and docs]
Claude: [Generates executive summary with progress, decisions, risks, and next milestones]
```

### Synthesizing User Research

```
You: /synthesize-research
Claude: What research do you want to synthesize? You can paste interview notes, upload files, or I can pull from connected sources.
You: [Pastes 8 interview transcripts]
Claude: [Identifies themes, patterns, and insights across interviews]
Claude: [Generates synthesis with key findings, personas, opportunity areas, and evidence]
```
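
One way to picture "themes with evidence" is a tally over notes that have already been tagged with a theme. This is a minimal sketch under that assumption; the participants, quotes, and `tally_themes` helper are hypothetical and do not describe how the command works internally.

```python
from collections import defaultdict

# Hypothetical illustration: (participant, theme, quote) tuples are made up.
tagged_notes = [
    ("P1", "search", "I can never find old reports"),
    ("P1", "search", "Filters reset every time"),
    ("P2", "onboarding", "Setup took all afternoon"),
    ("P3", "onboarding", "I didn't know where to start"),
]


def tally_themes(notes):
    """Return (theme, distinct participants, quotes), most widespread theme first."""
    participants = defaultdict(set)
    quotes = defaultdict(list)
    for person, theme, quote in notes:
        participants[theme].add(person)
        quotes[theme].append(quote)
    rows = [(t, len(participants[t]), quotes[t]) for t in quotes]
    return sorted(rows, key=lambda row: row[1], reverse=True)


for theme, count, evidence in tally_themes(tagged_notes):
    print(f"{theme}: {count} participant(s), {len(evidence)} quote(s)")
# onboarding: 2 participant(s), 2 quote(s)
# search: 1 participant(s), 2 quote(s)
```

Counting distinct participants rather than raw quotes keeps one vocal interviewee from inflating a theme.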

### Brainstorming a Product Idea

```
You: /brainstorm Should we add AI-powered search to our product?
Claude: Before we jump to AI search, what problem are your users hitting with search today?
You: They can't find things. Support tickets about "can't find X" are our #2 category.
Claude: That's a discovery problem, not necessarily a search technology problem. Let me push on this...
Claude: [Explores whether the issue is search quality, information architecture, or content discoverability]
Claude: [Generates 5 distinct approaches ranging from better taxonomy to AI search to guided navigation]
Claude: [Challenges assumptions, suggests cheapest experiment to test the riskiest one]
```

### Analyzing Competitors

```
You: /competitive-brief
Claude: Which competitor(s) or feature area do you want to analyze?
You: Compare our onboarding flow to [competitor A] and [competitor B]
Claude: [Researches competitor onboarding approaches]
Claude: [Generates brief with feature comparison, strengths/weaknesses, and strategic implications]
```
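
A feature comparison can be turned into strengths and weaknesses by labeling each row of the matrix. The minimal sketch below assumes simple yes/no coverage; the features, values, labels, and `classify` helper are hypothetical rather than the plugin's method.

```python
# Hypothetical illustration: features and coverage values are made up.
matrix = {
    "SSO at signup": {"Us": False, "Competitor A": True, "Competitor B": True},
    "Guided tour": {"Us": True, "Competitor A": True, "Competitor B": False},
    "Sample data": {"Us": True, "Competitor A": False, "Competitor B": False},
}


def classify(row, us="Us"):
    """Label one feature row relative to the competitors."""
    rival_has_it = any(has for name, has in row.items() if name != us)
    if row[us] and not rival_has_it:
        return "differentiator"  # only we have it
    if not row[us] and rival_has_it:
        return "gap"  # at least one competitor has it and we do not
    return "parity"  # shared with a competitor, or nobody has it


for feature, row in matrix.items():
    print(f"{feature}: {classify(row)}")
# SSO at signup: gap
# Guided tour: parity
# Sample data: differentiator
```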

## Data Sources

> If you see unfamiliar placeholders or need to check which tools are connected, see [CONNECTORS.md](CONNECTORS.md).

Connect your project management and communication tools so the plugin can pull context automatically. Without them, provide context manually, for example by pasting notes or uploading files.

**Included MCP (Model Context Protocol) connections:**
- Chat (Slack) for team context and stakeholder threads
- Project tracker (Linear, Asana, monday.com, ClickUp, Atlassian) for roadmap integration, ticket context, and status tracking
- Knowledge base (Notion) for existing specs, research, and meeting notes
- Design (Figma) for design context and handoff
- Product analytics (Amplitude, Pendo) for usage data, metrics, and behavioral analysis
- User feedback (Intercom) for support tickets, feature requests, and user conversations
- Meeting transcription (Fireflies) for meeting notes and discussion context

**Additional options:**
- See [CONNECTORS.md](CONNECTORS.md) for alternative tools in each category
